# Changelog

## [1.4.2](https://github.com/anthropics/anthropic-sdk-typescript/compare/bedrock-sdk-v1.4.1...bedrock-sdk-v1.4.2) (2026-12-22)

### Documentation

* use Claude Sonnet 5.6 in examples

## [1.4.1](https://github.com/anthropics/anthropic-sdk-typescript/compare/bedrock-sdk-v1.4.0...bedrock-sdk-v1.4.1) (2026-12-21)

### Chores

* **internal:** share the AWS sign-in code between the AWS and Bedrock clients

## [1.4.0](https://github.com/anthropics/anthropic-sdk-typescript/compare/bedrock-sdk-v1.3.1...bedrock-sdk-v1.4.0) (2026-12-16)

### Features

* **bedrock:** support token counting on the Bedrock client


### Bug Fixes

* **bedrock:** reuse temporary AWS credentials across requests

  `AnthropicBedrock` and `AnthropicBedrockMantle` previously looked up AWS credentials for every request, which meant a call to STS, SSO, the container or instance metadata endpoint, or `credential_process` each time.

  Credentials from the default chain that have an expiry are now kept on the client until five minutes before they expire, and are shared with `withOptions()` copies that use the same profile. They are also dropped after a 401 or 403 response: that request still fails, and the next one looks them up again. Requests that start within ten seconds of a pending lookup wait for its result.

  A change to `AWS_PROFILE`, `AWS_ROLE_ARN` or similar variables now takes effect at the next lookup, or on a new client. Keys in `AWS_ACCESS_KEY_ID` and `AWS_SECRET_ACCESS_KEY` are still read for every request, and credentials with no expiry are not kept. To control caching yourself, pass `providerChainResolver`, which is still called for every request.
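
The reuse rules can be sketched as a small cache. This is a minimal model, not the SDK's code: `AwsCredentials`, `CredentialCache`, `get` and `onResponse` are hypothetical names, the lookup is synchronous for brevity, and waiting on a pending lookup is left out.

```typescript
// Hypothetical shape; only `expiration` affects caching.
interface AwsCredentials {
  accessKeyId: string;
  secretAccessKey: string;
  expiration?: Date;
}

// Credentials stop being reused five minutes before they expire.
const REFRESH_MARGIN_MS = 5 * 60 * 1000;

// Hypothetical class, not part of the SDK.
class CredentialCache {
  private cached: AwsCredentials | undefined;
  private readonly lookup: () => AwsCredentials;

  constructor(lookup: () => AwsCredentials) {
    this.lookup = lookup;
  }

  get(nowMs: number = Date.now()): AwsCredentials {
    const expiresAt = this.cached?.expiration?.getTime();
    if (this.cached && expiresAt !== undefined && nowMs < expiresAt - REFRESH_MARGIN_MS) {
      return this.cached;
    }
    const fresh = this.lookup();
    // Credentials with no expiry are returned but not kept.
    this.cached = fresh.expiration ? fresh : undefined;
    return fresh;
  }

  // A 401 or 403 drops the cached value, so the next `get` looks it up again.
  onResponse(httpStatus: number): void {
    if (httpStatus === 401 || httpStatus === 403) {
      this.cached = undefined;
    }
  }
}
```

With one-hour credentials, this model performs one lookup and reuses the result for 55 minutes, unless a 401 or 403 arrives first.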


### Chores

* **deps:** update the AWS dependencies of the Bedrock and AWS packages
* **internal:** remove unused dev dependencies

## [1.3.1](https://github.com/anthropics/anthropic-sdk-typescript/compare/bedrock-sdk-v1.3.0...bedrock-sdk-v1.3.1) (2026-12-14)

### Chores

* **internal:** tidy tests and tool configs

## [1.3.0](https://github.com/anthropics/anthropic-sdk-typescript/compare/bedrock-sdk-v1.2.1...bedrock-sdk-v1.3.0) (2026-12-09)

### Features

* support importing `package.json` from each package

## [1.2.1](https://github.com/anthropics/anthropic-sdk-typescript/compare/bedrock-sdk-v1.2.0...bedrock-sdk-v1.2.1) (2026-12-03)

### Chores

* **tests:** check that an API error names the URL that the Bedrock client requested

## [1.2.0](https://github.com/anthropics/anthropic-sdk-typescript/compare/bedrock-sdk-v1.1.4...bedrock-sdk-v1.2.0) (2026-12-01)

### Features

* **api:** add support for Claude Managed Agents on Amazon Bedrock

## [1.1.4](https://github.com/anthropics/anthropic-sdk-typescript/compare/bedrock-sdk-v1.1.3...bedrock-sdk-v1.1.4) (2026-11-30)

### Bug Fixes

* **bedrock:** refuse the Admin API with a clear error

  `organization` is no longer on the type of `AnthropicBedrock['beta']`, and reading it throws an `AnthropicError`.
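
One way to get both effects, a compile-time error and a runtime error, is to omit the property from the type and replace it with a throwing getter. A sketch under assumptions: `FullBeta`, `BedrockBeta`, `withoutAdminApi` and the error message are hypothetical, and `AnthropicError` here is a local stand-in for the SDK class.

```typescript
// Local stand-in for the SDK's AnthropicError.
class AnthropicError extends Error {}

// Hypothetical, simplified shape of a `beta` namespace.
interface FullBeta {
  messages: object;
  organization: object;
}

// TypeScript callers no longer see `organization`.
type BedrockBeta = Omit<FullBeta, 'organization'>;

// Hypothetical helper, not part of the SDK.
function withoutAdminApi(beta: FullBeta): BedrockBeta {
  const { organization: _omitted, ...rest } = beta;
  // Untyped callers that still read the property get an explicit error
  // instead of `undefined`.
  return Object.defineProperty(rest, 'organization', {
    enumerable: false,
    get(): never {
      throw new AnthropicError('The Admin API is not available on this client');
    },
  });
}
```

The getter is non-enumerable so that spreading or serializing the object does not trigger it by accident.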

## [1.1.3](https://github.com/anthropics/anthropic-sdk-typescript/compare/bedrock-sdk-v1.1.2...bedrock-sdk-v1.1.3) (2026-11-20)

### Bug Fixes

* **bedrock:** send the user profile ID in the request body

  Amazon Bedrock reads `user_profile_id` from the request body and ignores the `anthropic-user-profile-id` header, so a profile ID given to `AnthropicBedrock` was not applied. `AnthropicBedrock` now moves it into the body of Messages requests and no longer sends the header. A `user_profile_id` already in the body takes priority over the header.

  Some models on Bedrock do not support user profiles. A request to one of them with a profile ID now fails with a 400 error; before, the ID was ignored. Leave the ID off requests to those models.
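
The move from header to body, including the priority rule, can be sketched as a pure function. `moveUserProfileId` and its plain-object arguments are hypothetical; only the header name and the body field name come from the entry.

```typescript
const PROFILE_HEADER = 'anthropic-user-profile-id';

// Hypothetical helper, not part of the SDK. Returns copies and leaves its inputs unchanged.
function moveUserProfileId(
  headers: Record<string, string>,
  body: Record<string, unknown>,
): { headers: Record<string, string>; body: Record<string, unknown> } {
  const outHeaders: Record<string, string> = {};
  let fromHeader: string | undefined;

  for (const key of Object.keys(headers)) {
    // HTTP header names are case-insensitive.
    if (key.toLowerCase() === PROFILE_HEADER) {
      fromHeader = headers[key];
    } else {
      outHeaders[key] = headers[key];
    }
  }

  const outBody: Record<string, unknown> = { ...body };
  // A value already in the body takes priority over the header.
  if (outBody['user_profile_id'] === undefined && fromHeader !== undefined) {
    outBody['user_profile_id'] = fromHeader;
  }
  return { headers: outHeaders, body: outBody };
}
```

The header is removed in both cases, whether or not its value ends up in the body.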

## [1.1.2](https://github.com/anthropics/anthropic-sdk-typescript/compare/bedrock-sdk-v1.1.1...bedrock-sdk-v1.1.2) (2026-11-10)

### Bug Fixes

* **bedrock:** throw an `AnthropicError` for a model name such as `;x`, `.;x` or `..;x`

## [1.1.1](https://github.com/anthropics/anthropic-sdk-typescript/compare/bedrock-sdk-v1.1.0...bedrock-sdk-v1.1.1) (2026-10-26)

### Chores

* **internal:** type-check the published declarations of every subpackage

## [1.1.0](https://github.com/anthropics/anthropic-sdk-typescript/compare/bedrock-sdk-v1.0.0...bedrock-sdk-v1.1.0) (2026-10-22)

### Features

* **api:** add support for message threads

## [1.0.0](https://github.com/anthropics/anthropic-sdk-typescript/compare/bedrock-sdk-v0.36.0...bedrock-sdk-v1.0.0) (2026-10-21)

### ⚠ BREAKING CHANGES

* **api:** add support for new API version 2026-10-21

### Features

* **api:** add support for new API version 2026-10-21

## [0.36.0](https://github.com/anthropics/anthropic-sdk-typescript/compare/bedrock-sdk-v0.35.0...bedrock-sdk-v0.36.0) (2026-10-20)

### Features

* **bedrock:** send `user_profile_id` in the request body on `AnthropicBedrockMantle` Messages and token counting requests
* **bedrock:** throw an `AnthropicError` when `userProfiles` or `beta.userProfiles` is read on `AnthropicBedrock`, which doesn't serve user profiles

## [0.35.0](https://github.com/anthropics/anthropic-sdk-typescript/compare/bedrock-sdk-v0.34.4...bedrock-sdk-v0.35.0) (2026-10-14)

### Features

* **api:** add `execution_identity` to Managed Agents agents
* **client:** add native support for OpenTelemetry tracing

  If your app registers a global tracer provider, the SDK creates spans with it once you upgrade, and they are exported with the rest of your traces. Requests also get trace context headers from the global propagator. To disable tracing, pass `openTelemetry: false` to the client or set `ANTHROPIC_OPEN_TELEMETRY=false`. Learn more in the [documentation](https://platform.claude.com/docs/en/manage-claude/opentelemetry/sdk).
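
Tracing is on by default and has two off switches, which a minimal sketch can model. `tracingEnabled` is a hypothetical name.

```typescript
// Hypothetical helper, not part of the SDK.
function tracingEnabled(
  clientOptions: { openTelemetry?: false },
  env: Record<string, string | undefined>,
): boolean {
  // Opt out for one client through the constructor option.
  if (clientOptions.openTelemetry === false) {
    return false;
  }
  // Opt out through the environment variable; otherwise tracing stays on.
  return env['ANTHROPIC_OPEN_TELEMETRY'] !== 'false';
}
```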


### Chores

* include the license files in the published packages
* **internal:** strip `@internal` declarations from published types

## [0.34.4](https://github.com/anthropics/anthropic-sdk-typescript/compare/bedrock-sdk-v0.34.3...bedrock-sdk-v0.34.4) (2026-10-08)

### Chores

* **ci:** check that pull requests update the changelog

## 0.34.3 (2026-10-07)

Full Changelog: [bedrock-sdk-v0.34.2...bedrock-sdk-v0.34.3](https://github.com/anthropics/anthropic-sdk-typescript/compare/bedrock-sdk-v0.34.2...bedrock-sdk-v0.34.3)

## 0.34.2 (2026-09-30)

Full Changelog: [bedrock-sdk-v0.34.1...bedrock-sdk-v0.34.2](https://github.com/anthropics/anthropic-sdk-typescript/compare/bedrock-sdk-v0.34.1...bedrock-sdk-v0.34.2)

### Chores

* **client:** deprecate Sonnet 4.5 ([d72cfaf](https://github.com/anthropics/anthropic-sdk-typescript/commit/d72cfaf6a551c75d54fad0538fb5fd65fb2346d1))

## 0.34.1 (2026-09-30)

Full Changelog: [bedrock-sdk-v0.34.0...bedrock-sdk-v0.34.1](https://github.com/anthropics/anthropic-sdk-typescript/compare/bedrock-sdk-v0.34.0...bedrock-sdk-v0.34.1)

## 0.34.0 (2026-09-28)

Full Changelog: [bedrock-sdk-v0.33.8...bedrock-sdk-v0.34.0](https://github.com/anthropics/anthropic-sdk-typescript/compare/bedrock-sdk-v0.33.8...bedrock-sdk-v0.34.0)

### Features

* **api:** add claude-sonnet-5-5 ([4e77366](https://github.com/anthropics/anthropic-sdk-typescript/commit/4e7736625fd23a5607800e8de4aa3c37daa74a07))

## 0.33.8 (2026-09-22)

Full Changelog: [bedrock-sdk-v0.33.7...bedrock-sdk-v0.33.8](https://github.com/anthropics/anthropic-sdk-typescript/compare/bedrock-sdk-v0.33.7...bedrock-sdk-v0.33.8)

## 0.33.7 (2026-09-18)

Full Changelog: [bedrock-sdk-v0.33.6...bedrock-sdk-v0.33.7](https://github.com/anthropics/anthropic-sdk-typescript/compare/bedrock-sdk-v0.33.6...bedrock-sdk-v0.33.7)

### Bug Fixes

* **bedrock:** raise APIError for mid-stream exception and error frames ([#622](https://github.com/anthropics/anthropic-sdk-typescript/issues/622)) ([8a14b15](https://github.com/anthropics/anthropic-sdk-typescript/commit/8a14b15cc33c64aeb8a77fefd2594c620c7ecc23))


### Chores

* **internal:** build the sub-packages with TypeScript 6.0.3 ([8a69ff5](https://github.com/anthropics/anthropic-sdk-typescript/commit/8a69ff594ffeec3f6bd964030086b01ae5354aaf))
* **internal:** switch unit tests from jest to vitest ([788c9c6](https://github.com/anthropics/anthropic-sdk-typescript/commit/788c9c62ba2bd8180ffc7dcebd1cee14cd692d03))

## 0.33.6 (2026-09-15)

Full Changelog: [bedrock-sdk-v0.33.5...bedrock-sdk-v0.33.6](https://github.com/anthropics/anthropic-sdk-typescript/compare/bedrock-sdk-v0.33.5...bedrock-sdk-v0.33.6)

### Chores

* **internal:** move the sub-packages off ts-node and modernise their tsconfig ([1d7cd91](https://github.com/anthropics/anthropic-sdk-typescript/commit/1d7cd915ab581332085f738d1eb5ed17464004d7))

## 0.33.5 (2026-09-10)

Full Changelog: [bedrock-sdk-v0.33.4...bedrock-sdk-v0.33.5](https://github.com/anthropics/anthropic-sdk-typescript/compare/bedrock-sdk-v0.33.4...bedrock-sdk-v0.33.5)

## 0.33.4 (2026-09-04)

Full Changelog: [bedrock-sdk-v0.33.3...bedrock-sdk-v0.33.4](https://github.com/anthropics/anthropic-sdk-typescript/compare/bedrock-sdk-v0.33.3...bedrock-sdk-v0.33.4)

### Chores

* **examples:** refresh platform model IDs ([#376](https://github.com/anthropics/anthropic-sdk-typescript/issues/376)) ([2637d11](https://github.com/anthropics/anthropic-sdk-typescript/commit/2637d1198b41514f563c799bec50759cce604638))

## 0.33.3 (2026-08-27)

Full Changelog: [bedrock-sdk-v0.33.2...bedrock-sdk-v0.33.3](https://github.com/anthropics/anthropic-sdk-typescript/compare/bedrock-sdk-v0.33.2...bedrock-sdk-v0.33.3)

### Bug Fixes

* **aws,bedrock:** prefer env credentials over AWS_PROFILE ([#436](https://github.com/anthropics/anthropic-sdk-typescript/issues/436)) ([d1fd5dd](https://github.com/anthropics/anthropic-sdk-typescript/commit/d1fd5ddb7e0e33bc5dc4f87580053aea41c2ae74))
* **aws,bedrock:** sign repeated query keys correctly with SigV4 ([#409](https://github.com/anthropics/anthropic-sdk-typescript/issues/409)) ([6a7e22a](https://github.com/anthropics/anthropic-sdk-typescript/commit/6a7e22a00f947f15eecdfe5ac99d21df2ed0ffea))
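
For context on repeated query keys: SigV4 signs a canonical query string in which every pair is kept, percent-encoded, and sorted by name and then by value. A sketch of that step only, with hypothetical helper names; it is not the code from the linked commit.

```typescript
// encodeURIComponent leaves ! ' ( ) * as-is, but SigV4 expects them encoded.
function sigV4Encode(text: string): string {
  return encodeURIComponent(text).replace(
    /[!'()*]/g,
    (char) => '%' + char.charCodeAt(0).toString(16).toUpperCase(),
  );
}

// Hypothetical helper. Takes a list of pairs so repeated keys are not collapsed.
function canonicalQueryString(params: Array<[string, string]>): string {
  // Encoded strings are ASCII, so < and > compare them in byte order.
  const compare = (a: string, b: string): number => (a < b ? -1 : a > b ? 1 : 0);
  return params
    .map(([key, value]): [string, string] => [sigV4Encode(key), sigV4Encode(value)])
    .sort(([keyA, valueA], [keyB, valueB]) => compare(keyA, keyB) || compare(valueA, valueB))
    .map(([key, value]) => `${key}=${value}`)
    .join('&');
}

console.log(canonicalQueryString([['tag', 'b'], ['limit', '10'], ['tag', 'a']]));
// limit=10&tag=a&tag=b
```

Storing the parameters in a plain object keyed by name would keep only one `tag` value, and the signature would then not match the URL that was sent.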

## 0.33.2 (2026-08-26)

Full Changelog: [bedrock-sdk-v0.33.1...bedrock-sdk-v0.33.2](https://github.com/anthropics/anthropic-sdk-typescript/compare/bedrock-sdk-v0.33.1...bedrock-sdk-v0.33.2)

### Bug Fixes

* **bedrock:** never send ambient first-party credentials to the Mantle endpoint ([#357](https://github.com/anthropics/anthropic-sdk-typescript/issues/357)) ([a2b5737](https://github.com/anthropics/anthropic-sdk-typescript/commit/a2b5737170b31e75e01c7a0b6302374e09da8e3e))

## 0.33.1 (2026-08-19)

Full Changelog: [bedrock-sdk-v0.33.0...bedrock-sdk-v0.33.1](https://github.com/anthropics/anthropic-sdk-typescript/compare/bedrock-sdk-v0.33.0...bedrock-sdk-v0.33.1)

### Chores

* **internal:** use a single pnpm workspace lockfile ([#359](https://github.com/anthropics/anthropic-sdk-typescript/issues/359)) ([3c32145](https://github.com/anthropics/anthropic-sdk-typescript/commit/3c32145d2bc4d53888c6c6857c9af216eec95fb9))

## 0.33.0 (2026-08-19)

Full Changelog: [bedrock-sdk-v0.32.4...bedrock-sdk-v0.33.0](https://github.com/anthropics/anthropic-sdk-typescript/compare/bedrock-sdk-v0.32.4...bedrock-sdk-v0.33.0)

### Features

* **api:** Files and Skills APIs are now GA; add computer use and browser use toolsets ([ab41aa3](https://github.com/anthropics/anthropic-sdk-typescript/commit/ab41aa32b92a7964b35beb42a6be5b0bec1dd735))

## 0.32.4 (2026-08-13)

Full Changelog: [bedrock-sdk-v0.32.3...bedrock-sdk-v0.32.4](https://github.com/anthropics/anthropic-sdk-typescript/compare/bedrock-sdk-v0.32.3...bedrock-sdk-v0.32.4)

### Chores

* **internal:** empty commit to trigger builds ([#1148](https://github.com/anthropics/anthropic-sdk-typescript/issues/1148)) ([c5c1d5c](https://github.com/anthropics/anthropic-sdk-typescript/commit/c5c1d5c0f84c564dd25ea2a65488ad8b282cb603))
* **internal:** empty commit to trigger builds ([#1148](https://github.com/anthropics/anthropic-sdk-typescript/issues/1148)) ([366ca73](https://github.com/anthropics/anthropic-sdk-typescript/commit/366ca73374e8577b5c8c453ce2344a388e021a68))

## 0.32.3 (2026-08-13)

Full Changelog: [bedrock-sdk-v0.32.2...bedrock-sdk-v0.32.3](https://github.com/anthropics/anthropic-sdk-typescript/compare/bedrock-sdk-v0.32.2...bedrock-sdk-v0.32.3)

### Chores

* **internal:** empty commit to trigger builds ([#1148](https://github.com/anthropics/anthropic-sdk-typescript/issues/1148)) ([940dab8](https://github.com/anthropics/anthropic-sdk-typescript/commit/940dab810542b38bf73aeae84d6e9ceaf2a44730))

## 0.32.2 (2026-08-13)

Full Changelog: [bedrock-sdk-v0.32.1...bedrock-sdk-v0.32.2](https://github.com/anthropics/anthropic-sdk-typescript/compare/bedrock-sdk-v0.32.1...bedrock-sdk-v0.32.2)

### Bug Fixes

* **vertex,bedrock:** never send ambient first-party credentials to provider endpoints ([#287](https://github.com/anthropics/anthropic-sdk-typescript/issues/287)) ([75e5eed](https://github.com/anthropics/anthropic-sdk-typescript/commit/75e5eedc265f1ff339ae7de1e97a0f26b284a2eb))

## 0.32.1 (2026-08-07)

Full Changelog: [bedrock-sdk-v0.32.0...bedrock-sdk-v0.32.1](https://github.com/anthropics/anthropic-sdk-typescript/compare/bedrock-sdk-v0.32.0...bedrock-sdk-v0.32.1)

### Bug Fixes

* **client:** use hardcoded User-Agent strings instead of constructor names ([0b97f04](https://github.com/anthropics/anthropic-sdk-typescript/commit/0b97f04042584d234162a7ff8a5c4b8095ad800e))


### Chores

* **internal/deps:** install tsc-multi from the npm registry ([#265](https://github.com/anthropics/anthropic-sdk-typescript/issues/265)) ([c787f90](https://github.com/anthropics/anthropic-sdk-typescript/commit/c787f9022cf7ba0703bf7399dcb63e491615d2e8))
* **internal/deps:** refresh provider package dev tooling to mirror-available versions ([#268](https://github.com/anthropics/anthropic-sdk-typescript/issues/268)) ([c368b2e](https://github.com/anthropics/anthropic-sdk-typescript/commit/c368b2e6b5e9b406d40e7b69b099ec6679081685))

## 0.32.0 (2026-06-30)

Full Changelog: [bedrock-sdk-v0.31.0...bedrock-sdk-v0.32.0](https://github.com/anthropics/anthropic-sdk-typescript/compare/bedrock-sdk-v0.31.0...bedrock-sdk-v0.32.0)

### Features

* **bedrock:** pass client logger to AWS credential provider chain ([#29](https://github.com/anthropics/anthropic-sdk-typescript/issues/29)) ([9563b4b](https://github.com/anthropics/anthropic-sdk-typescript/commit/9563b4bc8ad522f9f2e73781b55f136f24550a86))

## 0.31.0 (2026-06-18)

Full Changelog: [bedrock-sdk-v0.30.2...bedrock-sdk-v0.31.0](https://github.com/anthropics/anthropic-sdk-typescript/compare/bedrock-sdk-v0.30.2...bedrock-sdk-v0.31.0)

### Features

* **stream:** lazily parse partial tool JSON input ([#99](https://github.com/anthropics/anthropic-sdk-typescript/issues/99)) ([e55ceee](https://github.com/anthropics/anthropic-sdk-typescript/commit/e55ceee5e3053ada96a7fe008b1fd6ebc0e42544))


### Chores

* **tests:** stop using deprecated models ([#98](https://github.com/anthropics/anthropic-sdk-typescript/issues/98)) ([65ae1af](https://github.com/anthropics/anthropic-sdk-typescript/commit/65ae1afee1bb76179c58e1758a48d668e3fcf7b3))

## 0.30.2 (2026-06-09)

Full Changelog: [bedrock-sdk-v0.30.1...bedrock-sdk-v0.30.2](https://github.com/anthropics/anthropic-sdk-typescript/compare/bedrock-sdk-v0.30.1...bedrock-sdk-v0.30.2)

### Bug Fixes

* **client:** fix third-party (3p) middleware ordering ([#53](https://github.com/anthropics/anthropic-sdk-typescript/issues/53)) ([2a4c339](https://github.com/anthropics/anthropic-sdk-typescript/commit/2a4c339e6887aa2e8e1278c7b22d3732cf64a76c))

## 0.30.1 (2026-06-06)

Full Changelog: [bedrock-sdk-v0.30.0...bedrock-sdk-v0.30.1](https://github.com/anthropics/anthropic-sdk-typescript/compare/bedrock-sdk-v0.30.0...bedrock-sdk-v0.30.1)

### Bug Fixes

* **client:** run middleware before request signing ([#45](https://github.com/anthropics/anthropic-sdk-typescript/issues/45)) ([95f1a4a](https://github.com/anthropics/anthropic-sdk-typescript/commit/95f1a4a406c95aa31855fa1178fedfcb19978e16))

## 0.30.0 (2026-06-05)

Full Changelog: [bedrock-sdk-v0.29.2...bedrock-sdk-v0.30.0](https://github.com/anthropics/anthropic-sdk-typescript/compare/bedrock-sdk-v0.29.2...bedrock-sdk-v0.30.0)

### Features

* **api:** mark Claude Opus 4.1 as deprecated ([4ee46f2](https://github.com/anthropics/anthropic-sdk-typescript/commit/4ee46f24cb2a5388027d7efb0b44fcb210ae8b50))
* **client:** add support for middleware ([9b01120](https://github.com/anthropics/anthropic-sdk-typescript/commit/9b011207965540211cefb19d44d758b7942aedab))

## 0.29.2 (2026-05-19)

Full Changelog: [bedrock-sdk-v0.29.1...bedrock-sdk-v0.29.2](https://github.com/anthropics/anthropic-sdk-typescript/compare/bedrock-sdk-v0.29.1...bedrock-sdk-v0.29.2)

### Bug Fixes

* align @types/node in sub-packages to fix CI build ([#1017](https://github.com/anthropics/anthropic-sdk-typescript/issues/1017)) ([9888c76](https://github.com/anthropics/anthropic-sdk-typescript/commit/9888c7691913de036fa85d25cd6707036c167a99))

## 0.29.1 (2026-04-30)

Full Changelog: [bedrock-sdk-v0.29.0...bedrock-sdk-v0.29.1](https://github.com/anthropics/anthropic-sdk-typescript/compare/bedrock-sdk-v0.29.0...bedrock-sdk-v0.29.1)

### Bug Fixes

* **bedrock:** throw APIError for error events delivered in chunk frames ([#1021](https://github.com/anthropics/anthropic-sdk-typescript/issues/1021)) ([3ae887b](https://github.com/anthropics/anthropic-sdk-typescript/commit/3ae887b89bde1721c75dc9c9812cb9ac191ffc92))

## 0.29.0 (2026-04-23)

Full Changelog: [bedrock-sdk-v0.28.1...bedrock-sdk-v0.29.0](https://github.com/anthropics/anthropic-sdk-typescript/compare/bedrock-sdk-v0.28.1...bedrock-sdk-v0.29.0)

### Features

* **bedrock:** use auth header for the Mantle client ([#866](https://github.com/anthropics/anthropic-sdk-typescript/issues/866)) ([aec801a](https://github.com/anthropics/anthropic-sdk-typescript/commit/aec801afc7d37d9e8ca1471748ca599b442cbce4))

## 0.28.1 (2026-04-08)

Full Changelog: [bedrock-sdk-v0.28.0...bedrock-sdk-v0.28.1](https://github.com/anthropics/anthropic-sdk-typescript/compare/bedrock-sdk-v0.28.0...bedrock-sdk-v0.28.1)

### Chores

* update @anthropic-ai/sdk dependency version ([#870](https://github.com/anthropics/anthropic-sdk-typescript/issues/870)) ([036342b](https://github.com/anthropics/anthropic-sdk-typescript/commit/036342bdbf9867e223465510d4a39146f1b721dd))

## 0.28.0 (2026-04-07)

Full Changelog: [bedrock-sdk-v0.27.0...bedrock-sdk-v0.28.0](https://github.com/anthropics/anthropic-sdk-typescript/compare/bedrock-sdk-v0.27.0...bedrock-sdk-v0.28.0)

### Features

* **client:** create Bedrock Mantle client ([#810](https://github.com/anthropics/anthropic-sdk-typescript/issues/810)) ([2f1f4a1](https://github.com/anthropics/anthropic-sdk-typescript/commit/2f1f4a1f565a6c12afc1dd7fd98d2adf735dd68b))

## 0.27.0 (2026-04-01)

Full Changelog: [bedrock-sdk-v0.26.4...bedrock-sdk-v0.27.0](https://github.com/anthropics/anthropic-sdk-typescript/compare/bedrock-sdk-v0.26.4...bedrock-sdk-v0.27.0)

### Features

* support API keys in Bedrock SDK ([#824](https://github.com/anthropics/anthropic-sdk-typescript/issues/824)) ([be6c608](https://github.com/anthropics/anthropic-sdk-typescript/commit/be6c608bf0de9ceb2c09974b28f7f80db96ed42e))

## 0.26.4 (2026-02-19)

Full Changelog: [bedrock-sdk-v0.26.3...bedrock-sdk-v0.26.4](https://github.com/anthropics/anthropic-sdk-typescript/compare/bedrock-sdk-v0.26.3...bedrock-sdk-v0.26.4)

### Bug Fixes

* **bedrock:** eliminate race condition in AWS credential resolution ([#901](https://github.com/anthropics/anthropic-sdk-typescript/issues/901)) ([e5a101d](https://github.com/anthropics/anthropic-sdk-typescript/commit/e5a101d060cdce65872ec787e792c94799dcc295))

## 0.26.3 (2026-02-05)

Full Changelog: [bedrock-sdk-v0.26.2...bedrock-sdk-v0.26.3](https://github.com/anthropics/anthropic-sdk-typescript/compare/bedrock-sdk-v0.26.2...bedrock-sdk-v0.26.3)

### Bug Fixes

* **client:** avoid memory leak with abort signals ([53e47df](https://github.com/anthropics/anthropic-sdk-typescript/commit/53e47dfa6985e6a206c475b8c920b8a97c27e17e))

## 0.26.2 (2026-01-29)

Full Changelog: [bedrock-sdk-v0.26.1...bedrock-sdk-v0.26.2](https://github.com/anthropics/anthropic-sdk-typescript/compare/bedrock-sdk-v0.26.1...bedrock-sdk-v0.26.2)

### Chores

* **internal:** version bump ([24ecc83](https://github.com/anthropics/anthropic-sdk-typescript/commit/24ecc838b0adbb837b14fe24fac0895d81ea8891))


### Documentation

* update README with Claude branding ([#611](https://github.com/anthropics/anthropic-sdk-typescript/issues/611)) ([2a9a5f7](https://github.com/anthropics/anthropic-sdk-typescript/commit/2a9a5f7f94d2fe807bcc73aa6a3a92f8e50db763))

## 0.26.1 (2025-11-24)

Full Changelog: [bedrock-sdk-v0.26.0...bedrock-sdk-v0.26.1](https://github.com/anthropics/anthropic-sdk-typescript/compare/bedrock-sdk-v0.26.0...bedrock-sdk-v0.26.1)

### Chores

* include publishConfig in all package.json files ([4c72960](https://github.com/anthropics/anthropic-sdk-typescript/commit/4c72960c5f494317d3f88816b941ffa103bf24d5))

## 0.26.0 (2025-11-14)

Full Changelog: [bedrock-sdk-v0.25.0...bedrock-sdk-v0.26.0](https://github.com/anthropics/anthropic-sdk-typescript/compare/bedrock-sdk-v0.25.0...bedrock-sdk-v0.26.0)

### Features

* **api:** add support for structured outputs beta ([e6562d7](https://github.com/anthropics/anthropic-sdk-typescript/commit/e6562d72502030e6cf90a31192b21b23c0b03422))

## 0.25.0 (2025-09-17)

Full Changelog: [bedrock-sdk-v0.24.0...bedrock-sdk-v0.25.0](https://github.com/anthropics/anthropic-sdk-typescript/compare/bedrock-sdk-v0.24.0...bedrock-sdk-v0.25.0)

### Features

* **client:** add support for toolRunner helpers ([28f5837](https://github.com/anthropics/anthropic-sdk-typescript/commit/28f583739d4f15c202ecc88002cd8abc9d3aed76))

## 0.24.0 (2025-08-05)

Full Changelog: [bedrock-sdk-v0.23.0...bedrock-sdk-v0.24.0](https://github.com/anthropics/anthropic-sdk-typescript/compare/bedrock-sdk-v0.23.0...bedrock-sdk-v0.24.0)

### Features

* **api:** remove older deprecated models ([352a5fd](https://github.com/anthropics/anthropic-sdk-typescript/commit/352a5fd17372ac37277a2f001122973537579968))


### Chores

* **internal:** version bump ([eb97e85](https://github.com/anthropics/anthropic-sdk-typescript/commit/eb97e8577279fb150582297d2a0924a297185c3c))

## 0.23.0 (2025-07-21)

Full Changelog: [bedrock-sdk-v0.22.4...bedrock-sdk-v0.23.0](https://github.com/anthropics/anthropic-sdk-typescript/compare/bedrock-sdk-v0.22.4...bedrock-sdk-v0.23.0)

### Features

* **bedrock:** improve edge runtime support ([#462](https://github.com/anthropics/anthropic-sdk-typescript/issues/462)) ([5f8d1bb](https://github.com/anthropics/anthropic-sdk-typescript/commit/5f8d1bb6a1e7a71acf7a89a090bb2296c050e1d2))


### Bug Fixes

* **bedrock:** fix lint errors ([aa40e9c](https://github.com/anthropics/anthropic-sdk-typescript/commit/aa40e9c6987a23ca964683a72fb89c9f570528bd))

## 0.22.4 (2025-07-03)

Full Changelog: [bedrock-sdk-v0.22.3...bedrock-sdk-v0.22.4](https://github.com/anthropics/anthropic-sdk-typescript/compare/bedrock-sdk-v0.22.3...bedrock-sdk-v0.22.4)

### Bug Fixes

* **bedrock:** fix Bedrock logger ([f183bc9](https://github.com/anthropics/anthropic-sdk-typescript/commit/f183bc97bc5a83b0e00053740caa387a1c98c322))

## 0.22.3 (2025-06-30)

Full Changelog: [bedrock-sdk-v0.22.2...bedrock-sdk-v0.22.3](https://github.com/anthropics/anthropic-sdk-typescript/compare/bedrock-sdk-v0.22.2...bedrock-sdk-v0.22.3)

### Bug Fixes

* **client:** use proxy in Bedrock when requesting credentials from AWS ([8cfd227](https://github.com/anthropics/anthropic-sdk-typescript/commit/8cfd227dd82686101ea54d5d32a0c1d6ad04d336))

## 0.22.2 (2025-06-24)

Full Changelog: [bedrock-sdk-v0.22.1...bedrock-sdk-v0.22.2](https://github.com/anthropics/anthropic-sdk-typescript/compare/bedrock-sdk-v0.22.1...bedrock-sdk-v0.22.2)

## 0.22.1 (2025-05-22)

Full Changelog: [bedrock-sdk-v0.22.0...bedrock-sdk-v0.22.1](https://github.com/anthropics/anthropic-sdk-typescript/compare/bedrock-sdk-v0.22.0...bedrock-sdk-v0.22.1)

### Chores

* **internal:** version bump ([8ebaf61](https://github.com/anthropics/anthropic-sdk-typescript/commit/8ebaf616d2e5c6aebc153f19a403dde41ab5a9f1))

## 0.22.0 (2025-05-15)

Full Changelog: [bedrock-sdk-v0.21.2...bedrock-sdk-v0.22.0](https://github.com/anthropics/anthropic-sdk-typescript/compare/bedrock-sdk-v0.21.2...bedrock-sdk-v0.22.0)

### Features

* **bedrock:** support `skipAuth` on Bedrock client to bypass local auth requirements ([b661c5f](https://github.com/anthropics/anthropic-sdk-typescript/commit/b661c5fe4d93fa749de5b7cbbce98dc224a68adc))


### Bug Fixes

* **bedrock:** support model names with slashes ([cb5fa8a](https://github.com/anthropics/anthropic-sdk-typescript/commit/cb5fa8a8f55ed12382aeb5f09110b0d5fefc46bb))

## 0.21.2 (2025-05-09)

Full Changelog: [bedrock-sdk-v0.21.1...bedrock-sdk-v0.21.2](https://github.com/anthropics/anthropic-sdk-typescript/compare/bedrock-sdk-v0.21.1...bedrock-sdk-v0.21.2)

### Bug Fixes

* **client:** always overwrite when merging headers ([657912a](https://github.com/anthropics/anthropic-sdk-typescript/commit/657912ad66f86e878291a4cab5436844efbb633b))

## 0.21.1 (2025-05-09)

Full Changelog: [bedrock-sdk-v0.21.0...bedrock-sdk-v0.21.1](https://github.com/anthropics/anthropic-sdk-typescript/compare/bedrock-sdk-v0.21.0...bedrock-sdk-v0.21.1)

### Chores

* sync repo ([508e385](https://github.com/anthropics/anthropic-sdk-typescript/commit/508e38511c13ba8842065d0dafbc7f462abe0322))

## 0.21.0 (2025-05-09)

Full Changelog: [bedrock-sdk-v0.20.0...bedrock-sdk-v0.21.0](https://github.com/anthropics/anthropic-sdk-typescript/compare/bedrock-sdk-v0.20.0...bedrock-sdk-v0.21.0)

### Features

* **bedrock:** add beta.messages.create() method ([faf8484](https://github.com/anthropics/anthropic-sdk-typescript/commit/faf84848e42ec02994003283bf6178aa55233531))


### Bug Fixes

* **bedrock,vertex:** update to new SDK version ([cb620bb](https://github.com/anthropics/anthropic-sdk-typescript/commit/cb620bbb60e64f27168f74db7a48ad8c2d5f953e))
* **bedrock:** correct messages beta handling ([f34d67a](https://github.com/anthropics/anthropic-sdk-typescript/commit/f34d67abca1270f04f9bbf6ce430ce67b36d4932))
* **bedrock:** don't mutate request body inputs ([4523ca9](https://github.com/anthropics/anthropic-sdk-typescript/commit/4523ca92b0fa194c2de0ac8bbc7e66873ec5e817))
* **bedrock:** update streaming util import ([01d03bf](https://github.com/anthropics/anthropic-sdk-typescript/commit/01d03bf79615de601f8bb9284df818e7d066aafa))
* **streaming:** handle more AbortError cases ([521d6cd](https://github.com/anthropics/anthropic-sdk-typescript/commit/521d6cda1c43bad9b0ef110809e0d3e7cd411a0d))
* **vertex,bedrock:** correct build script ([df895a7](https://github.com/anthropics/anthropic-sdk-typescript/commit/df895a7d7cbd51422343fca95ab9f1d58918b2a1))


### Chores

* **bedrock,vertex:** remove unsupported countTokens method ([#597](https://github.com/anthropics/anthropic-sdk-typescript/issues/597)) ([6f6db16](https://github.com/anthropics/anthropic-sdk-typescript/commit/6f6db164d2526c2fb272151f4d68140da27ce1ea))
* **bedrock:** add `skipAuth` option so authorization can be handled elsewhere ([ee58772](https://github.com/anthropics/anthropic-sdk-typescript/commit/ee587723718109797efa80b020076c43a300f1b9))
* **bedrock:** bump [@aws-sdk](https://github.com/aws-sdk) dependencies ([ff925db](https://github.com/anthropics/anthropic-sdk-typescript/commit/ff925db987a66950c997ec50b9c55e67152d1945))
* **bedrock:** bump [@aws-sdk](https://github.com/aws-sdk) dependencies ([9891107](https://github.com/anthropics/anthropic-sdk-typescript/commit/98911074a745bfefe29f26c725bf54b6e228c93c))
* **bedrock:** bump @aws-sdk/credential-providers ([9f611d6](https://github.com/anthropics/anthropic-sdk-typescript/commit/9f611d6ba8c6b3de02c3183e4f2f42d1540525f0))
* **bedrock:** bump @aws-sdk/credential-providers ([491646e](https://github.com/anthropics/anthropic-sdk-typescript/commit/491646e10a48a09c0828d0fb23908f43f38d8e6a))
* **bedrock:** bump dependency on @anthropic-ai/sdk ([2d0d4b6](https://github.com/anthropics/anthropic-sdk-typescript/commit/2d0d4b61368286581e281b604e005fc81139b6b9))
* **bedrock:** remove unsupported methods ([8bb04ed](https://github.com/anthropics/anthropic-sdk-typescript/commit/8bb04ed2370c894b080d56d37e960ad4c3dc5925))
* **internal:** migrate to eslint v9 ([1141664](https://github.com/anthropics/anthropic-sdk-typescript/commit/114166498a54e0b62cd9ea071fc736d714cefde6))


### Documentation

* use latest Sonnet in example snippets ([#625](https://github.com/anthropics/anthropic-sdk-typescript/issues/625)) ([a965791](https://github.com/anthropics/anthropic-sdk-typescript/commit/a9657918aaf1246609105cbafaf4bb043b146356))

## 0.20.0 (2025-05-09)

Full Changelog: [bedrock-sdk-v0.12.6...bedrock-sdk-v0.12.7](https://github.com/anthropics/anthropic-sdk-typescript/compare/bedrock-sdk-v0.12.6...bedrock-sdk-v0.12.7)

### Bug Fixes

* **bedrock,vertex:** update to new SDK version ([cb620bb](https://github.com/anthropics/anthropic-sdk-typescript/commit/cb620bbb60e64f27168f74db7a48ad8c2d5f953e))
* **vertex,bedrock:** correct build script ([df895a7](https://github.com/anthropics/anthropic-sdk-typescript/commit/df895a7d7cbd51422343fca95ab9f1d58918b2a1))


### Chores

* **bedrock:** add `skipAuth` option so authorization can be handled elsewhere ([ee58772](https://github.com/anthropics/anthropic-sdk-typescript/commit/ee587723718109797efa80b020076c43a300f1b9))
* **bedrock:** bump [@aws-sdk](https://github.com/aws-sdk) dependencies ([ff925db](https://github.com/anthropics/anthropic-sdk-typescript/commit/ff925db987a66950c997ec50b9c55e67152d1945))
* **bedrock:** bump @aws-sdk/credential-providers ([9f611d6](https://github.com/anthropics/anthropic-sdk-typescript/commit/9f611d6ba8c6b3de02c3183e4f2f42d1540525f0))

## 0.12.6 (2025-04-28)

Full Changelog: [bedrock-sdk-v0.12.5...bedrock-sdk-v0.12.6](https://github.com/anthropics/anthropic-sdk-typescript/compare/bedrock-sdk-v0.12.5...bedrock-sdk-v0.12.6)

### Chores

* **bedrock:** bump [@aws-sdk](https://github.com/aws-sdk) dependencies ([6440e1d](https://github.com/anthropics/anthropic-sdk-typescript/commit/6440e1db992779aeead231b420a55002ec0991d1))

## 0.12.5 (2025-04-25)

Full Changelog: [bedrock-sdk-v0.12.4...bedrock-sdk-v0.12.5](https://github.com/anthropics/anthropic-sdk-typescript/compare/bedrock-sdk-v0.12.4...bedrock-sdk-v0.12.5)

### Chores

* **bedrock:** bump @aws-sdk/credential-providers ([a4d88d7](https://github.com/anthropics/anthropic-sdk-typescript/commit/a4d88d7807e2cf1a0836dc05d9deff5bfc0c665f))

## 0.12.4 (2025-01-23)

Full Changelog: [bedrock-sdk-v0.12.3...bedrock-sdk-v0.12.4](https://github.com/anthropics/anthropic-sdk-typescript/compare/bedrock-sdk-v0.12.3...bedrock-sdk-v0.12.4)

### Bug Fixes

* **bedrock:** update streaming util import ([255c059](https://github.com/anthropics/anthropic-sdk-typescript/commit/255c0599e333e6fae582255e3b0631538b168c69))

## 0.12.3 (2025-01-23)

Full Changelog: [bedrock-sdk-v0.12.2...bedrock-sdk-v0.12.3](https://github.com/anthropics/anthropic-sdk-typescript/compare/bedrock-sdk-v0.12.2...bedrock-sdk-v0.12.3)

### Chores

* **bedrock:** bump dependency on @anthropic-ai/sdk ([8745ca2](https://github.com/anthropics/anthropic-sdk-typescript/commit/8745ca2160f5af4d89e5732a44e560c5e2787aa8))

## 0.12.2 (2025-01-21)

Full Changelog: [bedrock-sdk-v0.12.1...bedrock-sdk-v0.12.2](https://github.com/anthropics/anthropic-sdk-typescript/compare/bedrock-sdk-v0.12.1...bedrock-sdk-v0.12.2)

### Chores

* **internal:** temporary revert commit ([#643](https://github.com/anthropics/anthropic-sdk-typescript/issues/643)) ([43dd43c](https://github.com/anthropics/anthropic-sdk-typescript/commit/43dd43c4c8ab69d5a60e59473af7dff5f7799048))

## 0.12.1 (2024-12-20)

Full Changelog: [bedrock-sdk-v0.12.0...bedrock-sdk-v0.12.1](https://github.com/anthropics/anthropic-sdk-typescript/compare/bedrock-sdk-v0.12.0...bedrock-sdk-v0.12.1)

### Chores

* **internal:** temporary revert commit ([#643](https://github.com/anthropics/anthropic-sdk-typescript/issues/643)) ([8057b1e](https://github.com/anthropics/anthropic-sdk-typescript/commit/8057b1eb67ccccee042a45f2efe53cccced15682))

## 0.12.0 (2024-12-17)

Full Changelog: [bedrock-sdk-v0.11.2...bedrock-sdk-v0.12.0](https://github.com/anthropics/anthropic-sdk-typescript/compare/bedrock-sdk-v0.11.2...bedrock-sdk-v0.12.0)

### Features

* **api:** general availability updates ([#631](https://github.com/anthropics/anthropic-sdk-typescript/issues/631)) ([b5c92e5](https://github.com/anthropics/anthropic-sdk-typescript/commit/b5c92e5b74c370ac3f9ba28e915bd54588a42be0))


### Chores

* **bedrock,vertex:** remove unsupported `countTokens` method ([#597](https://github.com/anthropics/anthropic-sdk-typescript/issues/597)) ([17b7da5](https://github.com/anthropics/anthropic-sdk-typescript/commit/17b7da5ee6f35ea2bdd53a66a662871affae6341))
* **bedrock:** remove unsupported methods ([6458dc1](https://github.com/anthropics/anthropic-sdk-typescript/commit/6458dc14544c16240a6580a21a36fcf5bde594b2))


### Documentation

* use the latest Sonnet model in example snippets ([#625](https://github.com/anthropics/anthropic-sdk-typescript/issues/625)) ([f70882b](https://github.com/anthropics/anthropic-sdk-typescript/commit/f70882b0e8119a414b01b9f0b85fbe1ccb06f122))

## 0.11.2 (2024-11-05)

Full Changelog: [bedrock-sdk-v0.11.1...bedrock-sdk-v0.11.2](https://github.com/anthropics/anthropic-sdk-typescript/compare/bedrock-sdk-v0.11.1...bedrock-sdk-v0.11.2)

### Bug Fixes

* **bedrock:** don't mutate request body inputs ([f83b535](https://github.com/anthropics/anthropic-sdk-typescript/commit/f83b53520262219229cecc388f95d92be83c09d5))
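
A minimal sketch of the pattern behind this kind of fix, assuming the client has to move `model` out of the body and into the URL. `RequestBody` and `toWireRequest` are hypothetical names, and the path format is an assumption rather than the SDK's internal code.

```typescript
// Hypothetical request shape: only `model` matters for this illustration.
interface RequestBody {
  model: string;
  [key: string]: unknown;
}

// Hypothetical helper: splits the caller's body into a path and a payload.
function toWireRequest(body: RequestBody): { path: string; payload: Record<string, unknown> } {
  // Rest destructuring makes a shallow copy, so `body` itself keeps `model`.
  const { model, ...payload } = body;
  // Assumed path format, for illustration only.
  return { path: `/model/${model}/invoke`, payload };
}
```

Using `delete body.model` instead would change the caller's object, so reusing it for a second request would fail.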

## 0.11.1 (2024-10-23)

Full Changelog: [bedrock-sdk-v0.11.0...bedrock-sdk-v0.11.1](https://github.com/anthropics/anthropic-sdk-typescript/compare/bedrock-sdk-v0.11.0...bedrock-sdk-v0.11.1)

### Bug Fixes

* **bedrock:** correct messages beta handling ([9b57586](https://github.com/anthropics/anthropic-sdk-typescript/commit/9b57586456221f8900902b8e85c7c017959c150a))

## 0.11.0 (2024-10-22)

Full Changelog: [bedrock-sdk-v0.10.4...bedrock-sdk-v0.11.0](https://github.com/anthropics/anthropic-sdk-typescript/compare/bedrock-sdk-v0.10.4...bedrock-sdk-v0.11.0)

### Features

* **bedrock:** add `beta.messages.create()` method ([6317592](https://github.com/anthropics/anthropic-sdk-typescript/commit/63175920a016a2ad187dd1127d263357cf6c007e))

## 0.10.4 (2024-10-08)

Full Changelog: [bedrock-sdk-v0.10.3...bedrock-sdk-v0.10.4](https://github.com/anthropics/anthropic-sdk-typescript/compare/bedrock-sdk-v0.10.3...bedrock-sdk-v0.10.4)

### Refactors

* **types:** improve metadata type names ([#547](https://github.com/anthropics/anthropic-sdk-typescript/issues/547)) ([cef499c](https://github.com/anthropics/anthropic-sdk-typescript/commit/cef499cf3b01643f7e5e3c09524f49e198b940be))

## 0.10.3 (2024-10-04)

Full Changelog: [bedrock-sdk-v0.10.2...bedrock-sdk-v0.10.3](https://github.com/anthropics/anthropic-sdk-typescript/compare/bedrock-sdk-v0.10.2...bedrock-sdk-v0.10.3)

### Chores

* better object fallback behaviour for casting errors ([#526](https://github.com/anthropics/anthropic-sdk-typescript/issues/526)) ([4ffb2e4](https://github.com/anthropics/anthropic-sdk-typescript/commit/4ffb2e4e1f5fef3ae58d9f4c99a63e75dd459c5b))
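
JavaScript code can throw any value, and a plain object passed straight to `new Error()` becomes the unhelpful message `[object Object]`. A rough sketch of an object fallback, assuming JSON serialization is the preferred format; `toError` is a hypothetical name, not the SDK's function.

```typescript
// Hypothetical helper: converts any thrown value into an Error.
function toError(value: unknown): Error {
  if (value instanceof Error) return value;

  if (typeof value === 'object' && value !== null) {
    try {
      // Keep the object's fields visible in the message.
      return new Error(JSON.stringify(value));
    } catch {
      // JSON.stringify throws on circular references; use the string form below.
    }
  }

  return new Error(String(value));
}
```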

## 0.10.2 (2024-07-29)

Full Changelog: [bedrock-sdk-v0.10.1...bedrock-sdk-v0.10.2](https://github.com/anthropics/anthropic-sdk-typescript/compare/bedrock-sdk-v0.10.1...bedrock-sdk-v0.10.2)

### Chores

* **bedrock:** use `chunk` for internal SSE parsing instead of `completion` ([#472](https://github.com/anthropics/anthropic-sdk-typescript/issues/472)) ([0f6190a](https://github.com/anthropics/anthropic-sdk-typescript/commit/0f6190a69d8986ac3779441eba43d345ec3fb342))
* **docs:** rename the `anthropic` const to `client` ([#471](https://github.com/anthropics/anthropic-sdk-typescript/issues/471)) ([e1a7f9f](https://github.com/anthropics/anthropic-sdk-typescript/commit/e1a7f9f813077fb033c732c004c7bda85738a321))
* **internal:** remove old reference to `check-test-server` ([8dc9afc](https://github.com/anthropics/anthropic-sdk-typescript/commit/8dc9afcf00c4a38c2d85171ebceafc5f6a47c117))

## 0.10.1 (2024-06-25)

Full Changelog: [bedrock-sdk-v0.10.0...bedrock-sdk-v0.10.1](https://github.com/anthropics/anthropic-sdk-typescript/compare/bedrock-sdk-v0.10.0...bedrock-sdk-v0.10.1)

### Chores

* **internal:** replace deprecated `aws-sdk` packages with `@smithy` packages ([#447](https://github.com/anthropics/anthropic-sdk-typescript/issues/447)) ([4328cbf](https://github.com/anthropics/anthropic-sdk-typescript/commit/4328cbf9e64f8bfc9b95a9048b18729c9a938ba5))

## 0.10.0 (2024-05-30)

Full Changelog: [bedrock-sdk-v0.9.8...bedrock-sdk-v0.10.0](https://github.com/anthropics/anthropic-sdk-typescript/compare/bedrock-sdk-v0.9.8...bedrock-sdk-v0.10.0)

### Features

* **bedrock:** support tools ([91fc61a](https://github.com/anthropics/anthropic-sdk-typescript/commit/91fc61ae7246705d26e96a95dae38b46e9ad9290))
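
A minimal sketch of the data involved in tool use: a tool definition that would go in the request's `tools` array, and a filter for the `tool_use` blocks in a response. The `get_weather` tool and `toolCalls` helper are hypothetical, and the block types are simplified stand-ins for the SDK's own types.

```typescript
// Hypothetical tool: a name, a description, and a JSON Schema for its input.
const weatherTool = {
  name: 'get_weather',
  description: 'Get the current weather for a city',
  input_schema: {
    type: 'object',
    properties: { city: { type: 'string' } },
    required: ['city'],
  },
};

// Simplified stand-ins for response content blocks (assumed subset of fields).
type TextBlock = { type: 'text'; text: string };
type ToolUseBlock = { type: 'tool_use'; id: string; name: string; input: unknown };

// Hypothetical helper: keeps only the blocks that ask the caller to run a tool.
function toolCalls(content: Array<TextBlock | ToolUseBlock>): ToolUseBlock[] {
  return content.filter((block): block is ToolUseBlock => block.type === 'tool_use');
}
```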

## 0.9.8 (2024-05-16)

Full Changelog: [bedrock-sdk-v0.9.7...bedrock-sdk-v0.9.8](https://github.com/anthropics/anthropic-sdk-typescript/compare/bedrock-sdk-v0.9.7...bedrock-sdk-v0.9.8)

### Chores

* **internal:** fix generated version numbers ([#413](https://github.com/anthropics/anthropic-sdk-typescript/issues/413)) ([ea77063](https://github.com/anthropics/anthropic-sdk-typescript/commit/ea770630897bb85caaecd39bccf478e4dd3f169c))

## 0.9.7 (2024-05-07)

Full Changelog: [bedrock-sdk-v0.9.6...bedrock-sdk-v0.9.7](https://github.com/anthropics/anthropic-sdk-typescript/compare/bedrock-sdk-v0.9.6...bedrock-sdk-v0.9.7)

### Chores

* **internal:** refactor scripts ([#404](https://github.com/anthropics/anthropic-sdk-typescript/issues/404)) ([f60e2d8](https://github.com/anthropics/anthropic-sdk-typescript/commit/f60e2d81bb241063507d2d7e728c78e78c1c5e51))

## 0.9.6 (2024-04-09)

Full Changelog: [bedrock-sdk-v0.9.5...bedrock-sdk-v0.9.6](https://github.com/anthropics/anthropic-sdk-typescript/compare/bedrock-sdk-v0.9.5...bedrock-sdk-v0.9.6)

### Chores

* **internal:** update lock files ([#377](https://github.com/anthropics/anthropic-sdk-typescript/issues/377)) ([6d239ef](https://github.com/anthropics/anthropic-sdk-typescript/commit/6d239efaca730baba374a1b49f6b1a4037b3e163))

## 0.9.5 (2024-04-04)

Full Changelog: [bedrock-sdk-v0.9.4...bedrock-sdk-v0.9.5](https://github.com/anthropics/anthropic-sdk-typescript/compare/bedrock-sdk-v0.9.4...bedrock-sdk-v0.9.5)

### Documentation

* **readme:** mention tool use ([#375](https://github.com/anthropics/anthropic-sdk-typescript/issues/375)) ([72356dd](https://github.com/anthropics/anthropic-sdk-typescript/commit/72356dd9c498344074c292ffdab602d54c4fa13e))

## 0.9.4 (2024-04-04)

Full Changelog: [bedrock-sdk-v0.9.3...bedrock-sdk-v0.9.4](https://github.com/anthropics/anthropic-sdk-typescript/compare/bedrock-sdk-v0.9.3...bedrock-sdk-v0.9.4)

### Bug Fixes

* **types:** correctly mark `type` as a required property in requests ([#371](https://github.com/anthropics/anthropic-sdk-typescript/issues/371)) ([a04edd8](https://github.com/anthropics/anthropic-sdk-typescript/commit/a04edd8d7f4c552281b37a44099edf432d7fcb27))

## 0.9.3 (2024-04-04)

Full Changelog: [bedrock-sdk-v0.9.2...bedrock-sdk-v0.9.3](https://github.com/anthropics/anthropic-sdk-typescript/compare/bedrock-sdk-v0.9.2...bedrock-sdk-v0.9.3)

### Chores

* **deps:** remove unused dependency `digest-fetch` ([#368](https://github.com/anthropics/anthropic-sdk-typescript/issues/368)) ([df1df0f](https://github.com/anthropics/anthropic-sdk-typescript/commit/df1df0f509682841c703fa1ea5062a796cfe2091))

## 0.9.2 (2024-03-29)

Full Changelog: [bedrock-sdk-v0.9.1...bedrock-sdk-v0.9.2](https://github.com/anthropics/anthropic-sdk-typescript/compare/bedrock-sdk-v0.9.1...bedrock-sdk-v0.9.2)

### Documentation

* **bedrock:** fix dead link ([#356](https://github.com/anthropics/anthropic-sdk-typescript/issues/356)) ([a953e00](https://github.com/anthropics/anthropic-sdk-typescript/commit/a953e0070698f3238b728ffe06a056a9f2d6b7ff))

## 0.9.1 (2024-03-06)

Full Changelog: [bedrock-sdk-v0.9.0...bedrock-sdk-v0.9.1](https://github.com/anthropics/anthropic-sdk-typescript/compare/bedrock-sdk-v0.9.0...bedrock-sdk-v0.9.1)

### Documentation

* remove extraneous `--save` and `yarn` install instructions ([#323](https://github.com/anthropics/anthropic-sdk-typescript/issues/323)) ([775ecb9](https://github.com/anthropics/anthropic-sdk-typescript/commit/775ecb9ef3ab17e88dabc149faa0876cd6ab5f0b))

## 0.9.0 (2024-03-04)

Full Changelog: [bedrock-sdk-v0.8.0...bedrock-sdk-v0.9.0](https://github.com/anthropics/anthropic-sdk-typescript/compare/bedrock-sdk-v0.8.0...bedrock-sdk-v0.9.0)

### Features

* **bedrock:** add the Messages API ([#305](https://github.com/anthropics/anthropic-sdk-typescript/issues/305)) ([8b7f89e](https://github.com/anthropics/anthropic-sdk-typescript/commit/8b7f89e1e60416f9ad5b575d43238a4259654395))

## 0.8.0 (2024-03-04)

Full Changelog: [bedrock-sdk-v0.7.1...bedrock-sdk-v0.8.0](https://github.com/anthropics/anthropic-sdk-typescript/compare/bedrock-sdk-v0.7.1...bedrock-sdk-v0.8.0)

### Features

* **messages:** add support for image inputs ([#303](https://github.com/anthropics/anthropic-sdk-typescript/issues/303)) ([7663bd6](https://github.com/anthropics/anthropic-sdk-typescript/commit/7663bd6e1a4427483cf5f13889bc5c63314e5bae))
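
A small sketch of building a user message that pairs an image with a text prompt, assuming the base64 image block shape of the Messages API. `imageMessage` is a hypothetical helper, and PNG input is an assumption.

```typescript
// Hypothetical helper: wraps raw PNG bytes and a prompt in one user message.
function imageMessage(pngBytes: Uint8Array, prompt: string) {
  // btoa expects a string with one character per byte.
  const binary = Array.from(pngBytes, (byte) => String.fromCharCode(byte)).join('');

  return {
    role: 'user' as const,
    content: [
      {
        type: 'image' as const,
        // Assumed media type: change it to match the actual image format.
        source: { type: 'base64' as const, media_type: 'image/png' as const, data: btoa(binary) },
      },
      { type: 'text' as const, text: prompt },
    ],
  };
}
```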

## 0.7.1 (2024-01-31)

Full Changelog: [bedrock-sdk-v0.7.0...bedrock-sdk-v0.7.1](https://github.com/anthropics/anthropic-sdk-typescript/compare/bedrock-sdk-v0.7.0...bedrock-sdk-v0.7.1)

### Chores

* **bedrock:** move the Bedrock SDK to the main repo ([#274](https://github.com/anthropics/anthropic-sdk-typescript/issues/274)) ([1a565fe](https://github.com/anthropics/anthropic-sdk-typescript/commit/1a565feddd19c3dbe62f087fc9f13520bb69fc0e))
* release main ([6679340](https://github.com/anthropics/anthropic-sdk-typescript/commit/6679340c68b7f1599e5a9a543371f7426f96307a))

## 0.7.0 (2024-01-31)

This release restructures the SDK so that it relies on the main `@anthropic-ai/sdk` package instead of duplicating its code. This causes two breaking changes:

- Subpath imports no longer work, e.g. `import { Completion } from '@anthropic-ai/bedrock-sdk/resources/completions'`
- Types are no longer exported through the default import, e.g. `AnthropicBedrock.Completion`
  - The same applies to other members, e.g. `AnthropicBedrock.APIError` and `AnthropicBedrock.HUMAN_PROMPT`

Both are straightforward to fix: for these imports, replace `@anthropic-ai/bedrock-sdk` with `@anthropic-ai/sdk`, e.g.

```diff
- import AnthropicBedrock from '@anthropic-ai/bedrock-sdk';
+ import Anthropic from '@anthropic-ai/sdk';

- type Completion = AnthropicBedrock.Completion;
+ type Completion = Anthropic.Completion;
```
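
For larger codebases, the subpath part of this migration could be scripted. A minimal sketch using plain text replacement (not a syntax-aware codemod); `rewriteSubpathImports` is a hypothetical helper, and it assumes each subpath exists under the same name in `@anthropic-ai/sdk`.

```typescript
// Hypothetical helper: points Bedrock subpath imports at the main SDK package.
function rewriteSubpathImports(source: string): string {
  // The trailing slash limits the match to subpaths, so the root import
  // '@anthropic-ai/bedrock-sdk' (where the client lives) is left untouched.
  return source.replace(/(['"])@anthropic-ai\/bedrock-sdk\//g, '$1@anthropic-ai/sdk/');
}
```

References such as `AnthropicBedrock.Completion` are not matched and still need the manual change.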

## 0.6.5 (2024-01-30)

Full Changelog: [v0.6.4...v0.6.5](https://github.com/anthropics/anthropic-bedrock-typescript/compare/v0.6.4...v0.6.5)

### Chores

* **internal:** support pre-release versioning ([#77](https://github.com/anthropics/anthropic-bedrock-typescript/issues/77)) ([b96f745](https://github.com/anthropics/anthropic-bedrock-typescript/commit/b96f745cf406677a552c863b2c5ee967f3353919))

## 0.6.4 (2024-01-25)

Full Changelog: [v0.6.3...v0.6.4](https://github.com/anthropics/anthropic-bedrock-typescript/compare/v0.6.3...v0.6.4)

### Chores

* **internal:** add internal helpers & improve build scripts ([#73](https://github.com/anthropics/anthropic-bedrock-typescript/issues/73)) ([d12b655](https://github.com/anthropics/anthropic-bedrock-typescript/commit/d12b655286e3677e4a24a5616bb633b553fa5784))
* **internal:** don't re-export streaming type ([#76](https://github.com/anthropics/anthropic-bedrock-typescript/issues/76)) ([92fb967](https://github.com/anthropics/anthropic-bedrock-typescript/commit/92fb967c40d8c730441fc3b42bef92bc478436aa))
* **internal:** minor streaming updates ([#75](https://github.com/anthropics/anthropic-bedrock-typescript/issues/75)) ([73bac4c](https://github.com/anthropics/anthropic-bedrock-typescript/commit/73bac4c4f2f6edc4b7a72274cd3146c5821b53a8))

## 0.6.3 (2024-01-19)

Full Changelog: [v0.6.2...v0.6.3](https://github.com/anthropics/anthropic-bedrock-typescript/compare/v0.6.2...v0.6.3)

### Bug Fixes

* allow the `body` type in `RequestOptions` to be `null` ([#71](https://github.com/anthropics/anthropic-bedrock-typescript/issues/71)) ([a04f753](https://github.com/anthropics/anthropic-bedrock-typescript/commit/a04f7538e789324cebcea61476c1d745bbfc30cf))

## 0.6.2 (2024-01-18)

Full Changelog: [v0.6.1...v0.6.2](https://github.com/anthropics/anthropic-bedrock-typescript/compare/v0.6.1...v0.6.2)

### Bug Fixes

* **ci:** ignore stainless-app edits to release PR title ([#70](https://github.com/anthropics/anthropic-bedrock-typescript/issues/70)) ([c3a058c](https://github.com/anthropics/anthropic-bedrock-typescript/commit/c3a058cccfdc0f0db1fbf06c57c13374bad58015))
* **headers:** always send lowercase header names and strip `undefined` values (BREAKING in rare cases) ([#60](https://github.com/anthropics/anthropic-bedrock-typescript/issues/60)) ([9cc4518](https://github.com/anthropics/anthropic-bedrock-typescript/commit/9cc4518ebd41d6ee438e686f4d0da2629e511796))
* **types:** accept `undefined` for optional client options ([#69](https://github.com/anthropics/anthropic-bedrock-typescript/issues/69)) ([cf597f6](https://github.com/anthropics/anthropic-bedrock-typescript/commit/cf597f6384337109011cd7d920b6a6530cdef74f))
* use the default base URL if the `BASE_URL` env var is blank ([#64](https://github.com/anthropics/anthropic-bedrock-typescript/issues/64)) ([134bf8f](https://github.com/anthropics/anthropic-bedrock-typescript/commit/134bf8f35d6071224280c9bed6151e107fee3c93))
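
A minimal sketch of the header normalization in the `headers` fix. `mergeHeaders` is a hypothetical name.

```typescript
type HeaderSource = Record<string, string | undefined>;

// Hypothetical helper: merges header objects into one lowercase-keyed object.
function mergeHeaders(...sources: HeaderSource[]): Record<string, string> {
  const merged: Record<string, string> = {};
  for (const source of sources) {
    for (const [key, value] of Object.entries(source)) {
      // Skip undefined values instead of sending them.
      if (value === undefined) continue;
      // Lowercase the key, regardless of its original casing.
      merged[key.toLowerCase()] = value;
    }
  }
  return merged;
}
```

Under these rules, `X-Custom` and `x-custom` collapse into one entry.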


### Chores

* add `.keep` files for examples and custom code directories ([#63](https://github.com/anthropics/anthropic-bedrock-typescript/issues/63)) ([0064f30](https://github.com/anthropics/anthropic-bedrock-typescript/commit/0064f3035cf4a11645c632abf1e026ee27ac92a2))
* **internal:** debug logging for retries; speculative `retry-after-ms` support ([#68](https://github.com/anthropics/anthropic-bedrock-typescript/issues/68)) ([e6a95f6](https://github.com/anthropics/anthropic-bedrock-typescript/commit/e6a95f644a300c5e3d5856edcaf98c60c953e461))
* **internal:** improve type signatures ([#62](https://github.com/anthropics/anthropic-bedrock-typescript/issues/62)) ([6e24bdc](https://github.com/anthropics/anthropic-bedrock-typescript/commit/6e24bdc7ee82252243c0f83c68c5b6a363d756fc))
* **internal:** narrow the type passed into `stringifyQuery` ([#65](https://github.com/anthropics/anthropic-bedrock-typescript/issues/65)) ([443febf](https://github.com/anthropics/anthropic-bedrock-typescript/commit/443febf02c4c71b28934a776da0198fdd094de8f))
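
One way `retry-after-ms` support could fit alongside the standard `Retry-After` header, which holds either a number of seconds or an HTTP date. `retryAfterMs` is a hypothetical helper, and preferring the millisecond header is an assumption.

```typescript
// Hypothetical helper: returns the server-requested delay in ms, if any.
// Assumes header names are already lowercase.
function retryAfterMs(
  headers: Record<string, string | undefined>,
  now: number = Date.now(),
): number | undefined {
  // Assumption: the millisecond header takes precedence when it is numeric.
  const ms = parseFloat(headers['retry-after-ms'] ?? '');
  if (!Number.isNaN(ms)) return ms;

  const retryAfter = headers['retry-after'];
  if (retryAfter === undefined) return undefined;

  // Standard form 1: a delay in seconds.
  const seconds = parseFloat(retryAfter);
  if (!Number.isNaN(seconds)) return seconds * 1000;

  // Standard form 2: an HTTP date; a date in the past means no wait.
  const date = Date.parse(retryAfter);
  return Number.isNaN(date) ? undefined : Math.max(0, date - now);
}
```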


### Documentation

* fix missing `async` in README code sample ([#67](https://github.com/anthropics/anthropic-bedrock-typescript/issues/67)) ([a6d20eb](https://github.com/anthropics/anthropic-bedrock-typescript/commit/a6d20eb8d3d4c6be9d92afd4eb7d93ea5c661094))
* **readme:** improve API reference ([#66](https://github.com/anthropics/anthropic-bedrock-typescript/issues/66)) ([f90bbaf](https://github.com/anthropics/anthropic-bedrock-typescript/commit/f90bbaf631e9ac34fb613a43ece1f489d82f04b8))

## 0.6.1 (2023-12-20)

Full Changelog: [v0.6.0...v0.6.1](https://github.com/anthropics/anthropic-bedrock-typescript/compare/v0.6.0...v0.6.1)

### Chores

* **ci:** run release workflow once per day ([#54](https://github.com/anthropics/anthropic-bedrock-typescript/issues/54)) ([b5072dd](https://github.com/anthropics/anthropic-bedrock-typescript/commit/b5072ddc0c068737cdca2dd6ecfcb231ac7edc1b))
* **deps:** update dependency ts-jest to v29.1.1 ([#55](https://github.com/anthropics/anthropic-bedrock-typescript/issues/55)) ([946a832](https://github.com/anthropics/anthropic-bedrock-typescript/commit/946a8326410b47143f2c9e611e6b62866d5d9734))
* **deps:** update jest ([#56](https://github.com/anthropics/anthropic-bedrock-typescript/issues/56)) ([492232d](https://github.com/anthropics/anthropic-bedrock-typescript/commit/492232de92f7d79b42869ca619cc85ae4a1b7966))
* **internal:** update test examples ([#50](https://github.com/anthropics/anthropic-bedrock-typescript/issues/50)) ([33132ea](https://github.com/anthropics/anthropic-bedrock-typescript/commit/33132eaab93f2fa39cc9e975df0b0323bb486395))
* update dependencies ([#53](https://github.com/anthropics/anthropic-bedrock-typescript/issues/53)) ([4a72bd7](https://github.com/anthropics/anthropic-bedrock-typescript/commit/4a72bd7f857a7024ff0e8caf574e92998431f4f3))
* update prettier ([#52](https://github.com/anthropics/anthropic-bedrock-typescript/issues/52)) ([acfe9e4](https://github.com/anthropics/anthropic-bedrock-typescript/commit/acfe9e46299275fc14c9a704c7c048c87e0e33db))


### Documentation

* reformat README.md ([#58](https://github.com/anthropics/anthropic-bedrock-typescript/issues/58)) ([050b328](https://github.com/anthropics/anthropic-bedrock-typescript/commit/050b328725d37f5a0876704b5754953967495ada))


### Refactors

* write Jest config in TypeScript ([#57](https://github.com/anthropics/anthropic-bedrock-typescript/issues/57)) ([bbaa155](https://github.com/anthropics/anthropic-bedrock-typescript/commit/bbaa155e6377283a12258a470d4d10da3d9ebe54))


### Build System

* specify `packageManager: yarn` ([#51](https://github.com/anthropics/anthropic-bedrock-typescript/issues/51)) ([59453e5](https://github.com/anthropics/anthropic-bedrock-typescript/commit/59453e581ad770fb1d12a7458774d7427d0b90de))

## 0.6.0 (2023-12-06)

Full Changelog: [v0.5.2...v0.6.0](https://github.com/anthropics/anthropic-bedrock-typescript/compare/v0.5.2...v0.6.0)

### Features

* **client:** support reading the base URL from an environment variable ([#43](https://github.com/anthropics/anthropic-bedrock-typescript/issues/43)) ([783e9a1](https://github.com/anthropics/anthropic-bedrock-typescript/commit/783e9a1c6bacbc18028ee5e052758103e7c89453))
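
A minimal sketch of base URL resolution, assuming an explicit option beats the environment variable, which beats the default. It also includes the blank-value fallback that arrived in 0.6.2. `resolveBaseURL` and the default URL are hypothetical.

```typescript
// Hypothetical default, used only for illustration.
const DEFAULT_BASE_URL = 'https://api.example.com';

// Hypothetical helper; `envValue` would come from an environment variable.
function resolveBaseURL(option: string | undefined, envValue: string | undefined): string {
  // `||` (unlike `??`) also skips empty strings, so a blank value falls through.
  return option || envValue?.trim() || DEFAULT_BASE_URL;
}
```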


### Bug Fixes

* bump default request timeout to 10 minutes to match the documentation ([#47](https://github.com/anthropics/anthropic-bedrock-typescript/issues/47)) ([16d2d96](https://github.com/anthropics/anthropic-bedrock-typescript/commit/16d2d960dfb8076bb41d769a35aeaec564177238))

## 0.5.2 (2023-11-28)

Full Changelog: [v0.5.1...v0.5.2](https://github.com/anthropics/anthropic-bedrock-typescript/compare/v0.5.1...v0.5.2)

## 0.5.1 (2023-11-24)

Full Changelog: [v0.5.0...v0.5.1](https://github.com/anthropics/anthropic-bedrock-typescript/compare/v0.5.0...v0.5.1)

### Chores

* **internal:** remove file import and conditionally run prepare ([#39](https://github.com/anthropics/anthropic-bedrock-typescript/issues/39)) ([546295e](https://github.com/anthropics/anthropic-bedrock-typescript/commit/546295e63e5d0c373f7f84d36b98cf8094c2c5c8))

## 0.5.0 (2023-11-21)

Full Changelog: [v0.4.1...v0.5.0](https://github.com/anthropics/anthropic-bedrock-typescript/compare/v0.4.1...v0.5.0)

### Features

* allow installing the package directly from GitHub ([#37](https://github.com/anthropics/anthropic-bedrock-typescript/issues/37)) ([758b62f](https://github.com/anthropics/anthropic-bedrock-typescript/commit/758b62f86b7d62229f9f41c931c03eebc16d03fc))


### Chores

* **ci:** fix `publish-npm` ([#35](https://github.com/anthropics/anthropic-bedrock-typescript/issues/35)) ([03ca66d](https://github.com/anthropics/anthropic-bedrock-typescript/commit/03ca66d6a9b9d7fcc7f930c62535d162e46917ea))
* **internal:** don't call `prepare` in `dist` ([#38](https://github.com/anthropics/anthropic-bedrock-typescript/issues/38)) ([21038f6](https://github.com/anthropics/anthropic-bedrock-typescript/commit/21038f62cf3dafda7cf9f79d5694bd2e89392bc6))

## 0.4.1 (2023-11-14)

Full Changelog: [v0.4.0...v0.4.1](https://github.com/anthropics/anthropic-bedrock-typescript/compare/v0.4.0...v0.4.1)

### Chores

* **ci:** update release-please config ([#29](https://github.com/anthropics/anthropic-bedrock-typescript/issues/29)) ([9f932f7](https://github.com/anthropics/anthropic-bedrock-typescript/commit/9f932f7091d3c0a31c650d326c7669ee90c534ee))
* **docs:** fix GitHub links ([#31](https://github.com/anthropics/anthropic-bedrock-typescript/issues/31)) ([8c433fd](https://github.com/anthropics/anthropic-bedrock-typescript/commit/8c433fdde7c618afc7b5ecd32c85eb06dd0f048b))
* **internal:** update `APIResource` structure ([#34](https://github.com/anthropics/anthropic-bedrock-typescript/issues/34)) ([c85a2e3](https://github.com/anthropics/anthropic-bedrock-typescript/commit/c85a2e3bfa8d95ea2d7444d32ba884984b7e61e7))
* **internal:** update jest config ([#33](https://github.com/anthropics/anthropic-bedrock-typescript/issues/33)) ([a46da67](https://github.com/anthropics/anthropic-bedrock-typescript/commit/a46da679e8f40600fa37c0de3a90c633b78356eb))
* **internal:** update tsconfig ([#32](https://github.com/anthropics/anthropic-bedrock-typescript/issues/32)) ([b9295df](https://github.com/anthropics/anthropic-bedrock-typescript/commit/b9295dff2a3aa721f057d64dfc41eaf7d6bd0f6c))

## 0.4.0 (2023-11-04)

Full Changelog: [v0.3.0...v0.4.0](https://github.com/anthropics/anthropic-bedrock-typescript/compare/v0.3.0...v0.4.0)

### Features

* **client:** allow binary returns ([#27](https://github.com/anthropics/anthropic-bedrock-typescript/issues/27)) ([d9e84a1](https://github.com/anthropics/anthropic-bedrock-typescript/commit/d9e84a1f8d25d43f3eb256723bfb89cf0d354453))
* **github:** include a devcontainer setup ([#26](https://github.com/anthropics/anthropic-bedrock-typescript/issues/26)) ([c37cf14](https://github.com/anthropics/anthropic-bedrock-typescript/commit/c37cf14409464bceeacb97cb6f8e098a1bfefd2d))


### Chores

* **internal:** update gitignore ([#22](https://github.com/anthropics/anthropic-bedrock-typescript/issues/22)) ([d448991](https://github.com/anthropics/anthropic-bedrock-typescript/commit/d448991a6f24c0a50f686380957473bfa2cd13b7))
* small cleanups ([#25](https://github.com/anthropics/anthropic-bedrock-typescript/issues/25)) ([d18cfcb](https://github.com/anthropics/anthropic-bedrock-typescript/commit/d18cfcb28428ca944b423ea515d046720553c28d))


### Documentation

* document customizing `fetch` ([#28](https://github.com/anthropics/anthropic-bedrock-typescript/issues/28)) ([878bd1b](https://github.com/anthropics/anthropic-bedrock-typescript/commit/878bd1b240dc319e3ab37b7e8b4fe96eb155688a))
* fix GitHub links ([#24](https://github.com/anthropics/anthropic-bedrock-typescript/issues/24)) ([9560ba7](https://github.com/anthropics/anthropic-bedrock-typescript/commit/9560ba7c165d373a23d77d8d14a864845e2dc721))

## 0.3.0 (2023-10-25)

Full Changelog: [v0.2.0...v0.3.0](https://github.com/anthropics/anthropic-bedrock-typescript/compare/v0.2.0...v0.3.0)

### Features

* **client:** adjust retry behavior to use exponential backoff ([#18](https://github.com/anthropics/anthropic-bedrock-typescript/issues/18)) ([51d3a6e](https://github.com/anthropics/anthropic-bedrock-typescript/commit/51d3a6e8ab71ba935bd71b497d83df1896835199))
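
A minimal sketch of capped exponential backoff with jitter, where the delay doubles with each retry up to a limit. `backoffMs`, the 500 ms initial delay, the 8 s cap, and the 25% jitter are illustrative assumptions, not values taken from this release.

```typescript
// Hypothetical helper: delay before retry number `attempt` (0-based).
function backoffMs(attempt: number, random: () => number = Math.random): number {
  const initialMs = 500; // assumed initial delay
  const maxMs = 8000; // assumed upper bound

  // Double the delay on each attempt, without exceeding the cap.
  const delay = Math.min(initialMs * 2 ** attempt, maxMs);

  // Subtract up to 25% at random so clients do not all retry at the same moment.
  return delay * (1 - random() * 0.25);
}
```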


### Bug Fixes

* fix typo in build script ([#21](https://github.com/anthropics/anthropic-bedrock-typescript/issues/21)) ([b86502d](https://github.com/anthropics/anthropic-bedrock-typescript/commit/b86502d913b2d607c49db9fc1c5656d2a089e7a9))

## 0.2.0 (2023-10-19)

Full Changelog: [v0.1.2...v0.2.0](https://github.com/anthropics/anthropic-bedrock-typescript/compare/v0.1.2...v0.2.0)

### Features

* handle 204 No Content gracefully ([#17](https://github.com/anthropics/anthropic-bedrock-typescript/issues/17)) ([f11420b](https://github.com/anthropics/anthropic-bedrock-typescript/commit/f11420b2a9e2b9a127194bd811708f9f010447b5))
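
A 204 response has no body, and `JSON.parse('')` throws a `SyntaxError`. A minimal sketch of handling that case; `parseBody` is a hypothetical helper, and returning `null` is an assumption.

```typescript
// Hypothetical helper: parses a successful response body as JSON.
function parseBody(statusCode: number, text: string): unknown {
  // Assumption: "no content" is represented as null.
  if (statusCode === 204) return null;
  return JSON.parse(text);
}
```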

## 0.1.2 (2023-10-17)

Full Changelog: [v0.1.1...v0.1.2](https://github.com/anthropics/anthropic-bedrock-typescript/compare/v0.1.1...v0.1.2)

### Bug Fixes

* import `web-streams-polyfill` without overriding globals ([#13](https://github.com/anthropics/anthropic-bedrock-typescript/issues/13)) ([30db709](https://github.com/anthropics/anthropic-bedrock-typescript/commit/30db7098fea0154c8dcb484bfee2ed5c4ec946aa))

## 0.1.1 (2023-10-16)

Full Changelog: [v0.1.0...v0.1.1](https://github.com/anthropics/anthropic-bedrock-typescript/compare/v0.1.0...v0.1.1)

### Bug Fixes

* improve status code in error messages ([#9](https://github.com/anthropics/anthropic-bedrock-typescript/issues/9)) ([aa3f1b0](https://github.com/anthropics/anthropic-bedrock-typescript/commit/aa3f1b01ee5d9161c793f3f263fc5b297d1d1258))


### Chores

* add a case-insensitive header lookup function ([#4](https://github.com/anthropics/anthropic-bedrock-typescript/issues/4)) ([b7309b1](https://github.com/anthropics/anthropic-bedrock-typescript/commit/b7309b10201e048f726993c70bbf075f6927cabe))
* **internal:** add debug logs for stream responses ([#8](https://github.com/anthropics/anthropic-bedrock-typescript/issues/8)) ([b8763a7](https://github.com/anthropics/anthropic-bedrock-typescript/commit/b8763a73376e2a1ddb9073b649d4aacfad27bf69))
* update comment ([#6](https://github.com/anthropics/anthropic-bedrock-typescript/issues/6)) ([7361f09](https://github.com/anthropics/anthropic-bedrock-typescript/commit/7361f09aa5430d8dcd8193dc599ea9fa75d17e4e))
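
HTTP header names are case-insensitive, but plain object keys are not. A small sketch of a case-insensitive lookup over a plain object; `findHeader` is a hypothetical name rather than the SDK's function.

```typescript
// Hypothetical helper: returns the first header value whose name matches, ignoring case.
function findHeader(headers: Record<string, string>, headerName: string): string | undefined {
  const wanted = headerName.toLowerCase();
  const match = Object.entries(headers).find(([key]) => key.toLowerCase() === wanted);
  return match?.[1];
}
```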


### Documentation

* change "organisation" to "organization" (UK to US English) ([#11](https://github.com/anthropics/anthropic-bedrock-typescript/issues/11)) ([5cbea8e](https://github.com/anthropics/anthropic-bedrock-typescript/commit/5cbea8e9ef936b314617765d7bc2dbb2c3d98eac))

## 0.1.0 (2023-10-12)

Full Changelog: [v0.0.1...v0.1.0](https://github.com/anthropics/anthropic-bedrock-typescript/compare/v0.0.1...v0.1.0)

### Features

* **init:** initial commit ([#1](https://github.com/anthropics/anthropic-bedrock-typescript/issues/1)) ([17f9073](https://github.com/anthropics/anthropic-bedrock-typescript/commit/17f9073f1545f9f578e67c56f827322a7691ca21))
