# <img src=".github/logo.svg" alt="" width="32"> Anthropic SDK for AWS Bedrock

[![NPM version](https://img.shields.io/npm/v/@anthropic-ai/bedrock-sdk.svg?color=blue)](https://npmjs.org/package/@anthropic-ai/bedrock-sdk)

This library provides convenient access to the Claude API via AWS Bedrock. See the [documentation](https://platform.claude.com/docs/en/build-with-claude/claude-on-amazon-bedrock) for more details.

For the direct Claude API at api.anthropic.com, see [`@anthropic-ai/sdk`](https://github.com/anthropics/anthropic-sdk-typescript).

## Installation

```sh
npm install @anthropic-ai/bedrock-sdk
```

## Usage

<!-- prettier-ignore -->
```js
import { AnthropicBedrock } from '@anthropic-ai/bedrock-sdk';

// Note: this assumes you have configured AWS credentials in a way
// that the AWS Node SDK will recognise, typically a shared `~/.aws/credentials`
// file or `AWS_ACCESS_KEY_ID` & `AWS_SECRET_ACCESS_KEY` environment variables.
//
// https://docs.aws.amazon.com/sdk-for-javascript/v3/developer-guide/setting-credentials-node.html
const client = new AnthropicBedrock();

async function main() {
  const message = await client.messages.create({
    model: 'global.anthropic.claude-sonnet-5-6',
    messages: [
      {
        role: 'user',
        content: 'Hello!',
      },
    ],
    max_tokens: 1024,
  });
  console.log(message);
}

main();
```
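
The example above logs the whole response object. If you only want the reply text, a minimal sketch is to collect the text blocks from `message.content`, assuming it is an array of blocks where text blocks have the shape `{ type: 'text', text: '...' }`. The `extractText` helper and `exampleMessage` are hypothetical names introduced for illustration; they are not part of the SDK.

```js
// Hypothetical helper (not part of the SDK): concatenates the text blocks of a message.
// Assumes `message.content` is an array of blocks that each have a `type` field.
function extractText(message) {
  return message.content
    .filter((block) => block.type === 'text') // skip any non-text blocks
    .map((block) => block.text)
    .join('');
}

// Hand-written stand-in for a response, not real API output.
const exampleMessage = {
  content: [
    { type: 'text', text: 'Hello! ' },
    { type: 'text', text: 'How can I help?' },
  ],
};

console.log(extractText(exampleMessage)); // prints "Hello! How can I help?"
```

Inside `main`, you could then call `console.log(extractText(message))`. Filtering on `type` avoids assuming that the first block is always text.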

### Custom Credential Provider (for non-Node environments)

In non-Node environments such as Vercel Edge Runtime, where the default AWS credential provider chain isn't available, you can supply your own credential resolver through the `providerChainResolver` option:

```js
import { AnthropicBedrock } from '@anthropic-ai/bedrock-sdk';

const customCredentialProvider = async () => {
  // Return an object that implements the AwsCredentialIdentityProvider interface
  return {
    accessKeyId: 'your-aws-access-key-id',
    secretAccessKey: 'your-aws-secret-access-key',
    sessionToken: 'your-aws-session-token', // Optional, if using temporary credentials
  };
};

const client = new AnthropicBedrock({
  awsRegion: 'us-east-1',
  providerChainResolver: async () => {
    return customCredentialProvider;
  },
});
```
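
To avoid hard-coding secrets, one option is to build the resolver from whatever object your runtime uses to expose environment variables or secrets. The sketch below keeps the same two-level shape as the example above (a resolver that returns a provider, which returns credentials). The `createProviderChainResolver` helper and its `env` parameter are hypothetical, and it assumes the secrets are stored under `AWS_ACCESS_KEY_ID`, `AWS_SECRET_ACCESS_KEY` and, optionally, `AWS_SESSION_TOKEN`.

```js
// Hypothetical helper (not part of the SDK). `env` is assumed to be a plain
// object holding your secrets under the variable names destructured below.
function createProviderChainResolver(env) {
  // The provider reads `env` each time it is called and resolves to credentials.
  const provider = async () => {
    const { AWS_ACCESS_KEY_ID, AWS_SECRET_ACCESS_KEY, AWS_SESSION_TOKEN } = env;
    if (!AWS_ACCESS_KEY_ID || !AWS_SECRET_ACCESS_KEY) {
      throw new Error('Missing AWS_ACCESS_KEY_ID or AWS_SECRET_ACCESS_KEY');
    }
    return {
      accessKeyId: AWS_ACCESS_KEY_ID,
      secretAccessKey: AWS_SECRET_ACCESS_KEY,
      sessionToken: AWS_SESSION_TOKEN, // undefined unless using temporary credentials
    };
  };

  // The resolver resolves to the provider function, not to the credentials themselves.
  return async () => provider;
}
```

You would then pass `providerChainResolver: createProviderChainResolver(env)` to the `AnthropicBedrock` constructor. Checking for the two required values means a missing secret produces an error that names the variables.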

For more details on how to use the SDK, see the [README.md for the main Anthropic SDK](https://github.com/anthropics/anthropic-sdk-typescript/tree/main#readme), which this library extends.

## Requirements

TypeScript >= 4.5 is supported.

The following runtimes are supported:

- Node.js 18 LTS or later ([non-EOL](https://endoflife.date/nodejs) versions only).
- Deno v1.28.0 or higher, using `import { AnthropicBedrock } from "npm:@anthropic-ai/bedrock-sdk"`.
- Bun 1.0 or later.
- Cloudflare Workers.
- Vercel Edge Runtime.
- Jest 28 or greater with the `"node"` environment (`"jsdom"` is not supported at this time).
- Nitro v2.6 or greater.

Note that React Native is not supported at this time.

If you are interested in other runtime environments, please open or upvote an issue on GitHub.
